# Claude Code ROI Measurement Guide

A guide to measuring the return on investment (ROI) of adopting Claude Code in your development organization.

## Overview

This repository walks through setting up telemetry, measuring costs, tracking productivity, and calculating ROI for Claude Code usage. Whether you're an individual developer or you manage a large engineering team, the guide provides the tools and metrics you need to make data-driven decisions about AI coding assistance.

## What's Included

- **Telemetry Setup**: Complete Prometheus and OpenTelemetry configuration
- **Cost Analysis**: Real usage patterns and pricing breakdowns across different plans
- **Productivity Metrics**: Key indicators for measuring developer efficiency
- **ROI Calculations**: Framework for calculating return on investment
- **Automated Reporting**: Integration with Linear for comprehensive productivity reports
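
To make the ROI item concrete, here is a minimal sketch using the standard definition of ROI (net benefit divided by cost). It assumes the benefit can be approximated as hours saved times a loaded hourly cost. The function names, parameters, and input numbers are hypothetical, and the full guide's framework may weigh other factors.

```python
# Hypothetical helpers. Assumption: benefit = hours saved * loaded hourly cost.
def monthly_roi(hours_saved: float, hourly_cost: float, tool_cost: float) -> float:
    """Return ROI as a ratio: (benefit - cost) / cost."""
    if tool_cost <= 0:
        raise ValueError("tool_cost must be positive")
    benefit = hours_saved * hourly_cost
    return (benefit - tool_cost) / tool_cost


def break_even_hours(hourly_cost: float, tool_cost: float) -> float:
    """Return the hours that must be saved for ROI to reach zero."""
    if hourly_cost <= 0:
        raise ValueError("hourly_cost must be positive")
    return tool_cost / hourly_cost


# Made-up inputs for illustration only, not measured results or real pricing.
roi = monthly_roi(hours_saved=10, hourly_cost=80, tool_cost=200)
print(f"ROI: {roi:.0%}")  # ROI: 300%
print(f"Break-even: {break_even_hours(80, 200)} hours")  # Break-even: 2.5 hours
```

Telemetry can measure spend directly, but hours saved is usually an estimate, so it can help to report the break-even figure alongside the ROI.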

## Key Metrics Tracked

- **Cost Metrics**: Total spend, cost per session, cost by model
- **Token Usage**: Input/output tokens, cache efficiency
- **Productivity**: PR count, commit frequency, session duration
- **Team Analytics**: Usage by developer, adoption rates
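
Several of these metrics can be derived from per-session records. The sketch below shows one way to do that, assuming a hypothetical `Session` record and `summarize` helper. Cache efficiency is cache-read tokens divided by uncached input plus cache-creation plus cache-read tokens. It also assumes adoption rate means active developers divided by team size; the full guide may define it differently.

```python
from collections import defaultdict
from dataclasses import dataclass


# Hypothetical record shape, not the actual telemetry schema.
@dataclass(frozen=True)
class Session:
    developer: str
    model: str
    cost_usd: float
    input_tokens: int  # uncached input tokens
    output_tokens: int
    cache_read_tokens: int
    cache_creation_tokens: int


def summarize(sessions: list[Session], team_size: int) -> dict:
    """Aggregate cost, token, and adoption metrics (hypothetical helper)."""
    if not sessions or team_size <= 0:
        raise ValueError("need at least one session and a positive team size")

    cost_by_model: dict[str, float] = defaultdict(float)
    for s in sessions:
        cost_by_model[s.model] += s.cost_usd

    total = sum(cost_by_model.values())
    uncached = sum(s.input_tokens for s in sessions)
    created = sum(s.cache_creation_tokens for s in sessions)
    cached = sum(s.cache_read_tokens for s in sessions)
    prompt_tokens = uncached + created + cached

    return {
        "total_spend": total,
        "cost_per_session": total / len(sessions),
        "cost_by_model": dict(cost_by_model),
        "input_tokens": uncached,
        "output_tokens": sum(s.output_tokens for s in sessions),
        # Share of all prompt tokens served from cache.
        "cache_efficiency": cached / prompt_tokens if prompt_tokens else 0.0,
        # Assumed definition: distinct active developers over team size.
        "adoption_rate": len({s.developer for s in sessions}) / team_size,
    }


# Made-up sample data for illustration only.
sample = [
    Session("dev-a", "model-x", 1.50, 1000, 400, 3000, 1000),
    Session("dev-a", "model-y", 0.50, 500, 200, 500, 500),
    Session("dev-b", "model-x", 1.00, 500, 300, 2500, 500),
]
report = summarize(sample, team_size=4)
print(report["cost_per_session"])  # 1.0
print(report["cache_efficiency"])  # 0.6
print(report["adoption_rate"])  # 0.5
```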

## Contents

- [`claude_code_roi_full.md`](claude_code_roi_full.md) - Complete implementation guide
- [`docker-compose.yml`](docker-compose.yml), [`prometheus.yml`](prometheus.yml), [`otel-collector-config.yaml`](otel-collector-config.yaml) - Docker Compose and metrics collection setup
- [`sample-report-output.md`](sample-report-output.md) - Example automated reports
- [`report-generation-prompt.md`](report-generation-prompt.md) - Prompt template for generating productivity reports

## Getting Started

Start with [`claude_code_roi_full.md`](claude_code_roi_full.md), which covers detailed setup instructions, real-world examples, and insights you can apply in your organization.
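
Once the metrics stack is running, a quick sanity check is to ask Prometheus which scrape targets are healthy. This is a minimal sketch using Prometheus's instant-query endpoint (`/api/v1/query`) and its built-in `up` metric. It assumes Prometheus is reachable at `http://localhost:9090` (check `docker-compose.yml` for the actual port); the helper names and the sample response values are hypothetical.

```python
import json
from urllib.parse import urlencode
from urllib.request import urlopen

# Assumption: Prometheus is published on its default port.
PROMETHEUS_URL = "http://localhost:9090"


def query_url(promql: str, base: str = PROMETHEUS_URL) -> str:
    """Build an instant-query URL (hypothetical helper)."""
    return f"{base}/api/v1/query?{urlencode({'query': promql})}"


def parse_vector(payload: dict, label: str) -> dict[str, float]:
    """Map one label's value to the sample value for each returned series."""
    if payload.get("status") != "success":
        raise RuntimeError(payload.get("error", "query failed"))
    # Each sample is [timestamp, "value"]; the value arrives as a string.
    return {
        series["metric"].get(label, ""): float(series["value"][1])
        for series in payload["data"]["result"]
    }


def target_health() -> dict[str, float]:
    """Return 1.0 for targets whose last scrape succeeded, 0.0 otherwise."""
    with urlopen(query_url("up"), timeout=5) as response:
        return parse_vector(json.load(response), "instance")


# Offline demo with a made-up response; the instance name is hypothetical.
sample_response = {
    "status": "success",
    "data": {
        "resultType": "vector",
        "result": [{"metric": {"instance": "collector:1234"}, "value": [0, "1"]}],
    },
}
print(parse_vector(sample_response, "instance"))  # {'collector:1234': 1.0}
```

Call `target_health()` against the live stack; a `0.0` means Prometheus could not scrape that target, so any metrics it exposes will be missing from your reports.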

## Contributing

This guide is based on real-world implementation experience. If you have additional insights or improvements, please open an issue or a pull request.

This guide was written by [Kashyap Coimbatore Murali](https://www.linkedin.com/in/kashyap-murali/).
