# A quickstart to measuring the return on your Claude Code investment

By: Kashyap Coimbatore Murali

## Executive summary

Coding tools like Claude Code promise to attach jetpacks to developers, and the data backs it up. With [79% of Claude Code conversations being automation tasks](https://www.anthropic.com/research/impact-software-development), teams are seeing productivity gains that go far beyond simple code completion, and the balance appears to shift from augmentation toward automation as models improve. During the June 12th cloud outage, I realized how dependent I'd become on Claude Code, even for fixing simple apostrophe errors in convoluted cURL commands.

Your team probably already understands the need for developer productivity tools, and because Claude Code reaches the model either directly through the Anthropic API or through your cloud provider, the key security concerns have been addressed. What you need now is telemetry to answer the important questions: Are developers actually using it? Which teams are getting the most value? What's our real cost per feature or bug fix?

This guide walks you through setting up observability with Claude Code using OpenTelemetry metrics. You'll get the complete setup - from Prometheus configuration to automated reporting - so your engineering leadership can make data-driven decisions about your AI tooling investment.

## Setting up your measurement infrastructure

### Quick Verification

Before diving into Prometheus, let's verify telemetry is working:

```bash
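export CLAUDE_CODE_ENABLE_TELEMETRY=1    # Turn on telemetry collection
export OTEL_METRICS_EXPORTER=console     # Print metrics to the terminal
export OTEL_METRIC_EXPORT_INTERVAL=1000  # Export every 1000 ms so output appears quickly
claude -p "hello world"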
```

**You should see output like this:**
```
=== Resource Attributes ===
{ 'service.name': 'claude-code', 'service.version': '1.0.17' }
===========================

{
  descriptor: {
    name: 'claude_code.cost.usage',
    type: 'COUNTER',
    description: 'Cost of the Claude Code session',
    unit: 'USD',
    valueType: 1
  },
  dataPointType: 3,
  dataPoints: [
    {
      attributes: {
        'user.id': '7b673f5715f2da49af2cdd341e0cad17fb3274f32d4ceed00d57d53da4e76fb2',
        'session.id': '092d99fc-ac17-4ee7-b310-57d387777c91',
        'model': 'claude-4-sonnet-20250514'
      },
      value: 0.000297
    }
  ]
}
```

### Prometheus Setup

For actual ROI measurement, you need Prometheus. Console output is just debugging - Prometheus gives you dashboards, historical data, and executive-ready visualizations.

First, grab the configuration files:

```bash
# Clone the configuration repo
git clone https://github.com/katchu11/claude-code-guide
cd claude-code-guide

# Start the monitoring stack in the background
docker-compose up -d
```

Configure Claude Code to export metrics over OTLP to the collector endpoint that feeds Prometheus:

```bash
# Enable telemetry
export CLAUDE_CODE_ENABLE_TELEMETRY=1

# Configure OTLP exporter  
export OTEL_METRICS_EXPORTER=otlp
export OTEL_EXPORTER_OTLP_PROTOCOL=grpc
export OTEL_EXPORTER_OTLP_ENDPOINT=http://localhost:4317

# Optional: Set authentication if required
# export OTEL_EXPORTER_OTLP_HEADERS="Authorization=Bearer your-token"

# Run Claude Code
claude
```

Common infrastructure endpoints:
- **Local development**: `http://localhost:4317`
- **Kubernetes**: `http://otel-collector.monitoring.svc.cluster.local:4317`
- **AWS**: Your Application Load Balancer endpoint
- **Datadog**: `https://otlp.datadoghq.com`
- **Honeycomb**: `https://api.honeycomb.io:443`
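If developers switch between environments, a small lookup keeps the endpoint in one place. This is a minimal sketch: the `otel_endpoint` function, the target names, and the `ALB_ENDPOINT` variable are hypothetical, while the URLs come from the list above.

```bash
# Hypothetical helper: print the OTLP endpoint for a named target.
otel_endpoint() {
  case "$1" in
    local)     echo "http://localhost:4317" ;;
    k8s)       echo "http://otel-collector.monitoring.svc.cluster.local:4317" ;;
    aws)       echo "${ALB_ENDPOINT:?set ALB_ENDPOINT to your load balancer URL}" ;;  # assumed variable
    datadog)   echo "https://otlp.datadoghq.com" ;;
    honeycomb) echo "https://api.honeycomb.io:443" ;;
    *)         echo "unknown target: $1" >&2; return 1 ;;
  esac
}

# Point Claude Code at the local collector.
OTEL_EXPORTER_OTLP_ENDPOINT="$(otel_endpoint local)"
export OTEL_EXPORTER_OTLP_ENDPOINT
```

Hosted vendors typically also expect an API key in `OTEL_EXPORTER_OTLP_HEADERS` and may require a different protocol or path, so check their OTLP docs before relying on the URL alone.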

### Key Prometheus Queries

Once data is flowing, these queries give you the insights you need:

```promql
# Total cost across all sessions
sum(claude_code_cost_usage_USD_total)
{} 0.43

# Token usage by type (input/output)
sum(claude_code_token_usage_tokens_total) by (type)
{type="input"} 751
{type="output"} 1863
{type="cacheCreation"} 2136
{type="cacheRead"} 78465

# Token usage by user email
sum(claude_code_token_usage_tokens_total) by (user_email)  
{user_email="user@company.com"} 83215

# Cost by model type
sum(claude_code_cost_usage_USD_total) by (model)
{model="claude-opus-4-20250514"} 0.429
{model="claude-3-5-haiku-20241022"} 0.0006

# Rate of token consumption over time (requires multiple data points)
rate(claude_code_token_usage_tokens_total[5m])
{type="input"} 2.5
{type="output"} 6.2
{type="cacheRead"} 261.5
```

![Prometheus Cost Time Series](screenshots/prometheus_cost_time_series.png)
*Prometheus interface showing claude_code_cost_usage_USD_total time series data with detailed metric breakdown and $0.107 tooltip value*

![Grafana Cost by Model](screenshots/grafana_cost_per_model.png) 
*Grafana visualization comparing Claude Code costs between Haiku and Opus models over time, showing usage patterns and cost distribution*

## Understanding Usage and Cost

Let's start with what Claude Code actually costs. Unlike fixed subscription tools, Claude Code has variable costs based on usage patterns.
### Token Usage Patterns

The `claude_code.token.usage` metric breaks down by:
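- **Input tokens**: Prompts, code, and other context sent to the model
- **Output tokens**: Code and text Claude generates
- **Cache tokens**: Context written to (`cacheCreation`) or read from (`cacheRead`) the prompt cache
- **Model type**: Different models have different costs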

**Usage Patterns by Plan Type:**

**Subscription Users (Pro/Max):**
- **Claude Pro**: predictable $20/month
- **Claude Max 5x**: $100/month for heavy development
- **Claude Max 20x**: $200/month for intensive workflows

**API Users (Pay-per-token) - Real Usage Patterns:**

> **Pro tip**: "ultrathink" triggers Claude's maximum thinking budget for complex analysis. The hierarchy is "think" < "think hard" < "think harder" < "ultrathink", and each level allocates more tokens to the reasoning budget. See Claude Code's [best practices doc](https://www.anthropic.com/engineering/claude-code-best-practices) for more info!

**Simple Development Tasks** (Haiku):
- Quick questions, simple functions, code snippets
- 200-500 input tokens, 10-50 output tokens
- $0.0001-0.0003 per simple query

*Real examples: Complex architectural analysis cost $0.34, simple "hello world" cost $0.0003*

### Cost Comparison

| Plan Type | Monthly Cost | Usage Limits (relative to Pro) | Best For |
|-----------|--------------|--------------|----------|
| **Claude Pro** | $20/month* | 1x | Individual developers, predictable cost |
| **Claude Max 5x** | $100/month | 5x | Heavy users, 50-200 Claude Code prompts/5hrs |
| **Claude Max 20x** | $200/month | 20x | Power users, 200-800 Claude Code prompts/5hrs |
| **API Usage** | Variable by model | Pay-per-token | Custom integrations, batch processing |

*Annual discounts may be available for subscription plans.

**API Pricing by Model:**
- **Haiku 3.5**: $0.80/$4.00 per million input/output tokens (fastest, cheapest)
- **Sonnet 4**: $3.00/$15.00 per million input/output tokens (balanced performance)
- **Opus 4**: $15.00/$75.00 per million input/output tokens (most capable)
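To turn those rates into a per-request figure, multiply each token count by its price and divide by one million. Here's a minimal sketch: the `estimate_cost` name and the token counts are hypothetical, and it covers only input and output tokens.

```bash
# Hypothetical helper: estimate_cost MODEL INPUT_TOKENS OUTPUT_TOKENS
# Prices are USD per million tokens, taken from the list above.
estimate_cost() {
  case "$1" in
    haiku)  in_price=0.80;  out_price=4.00 ;;
    sonnet) in_price=3.00;  out_price=15.00 ;;
    opus)   in_price=15.00; out_price=75.00 ;;
    *)      echo "unknown model: $1" >&2; return 1 ;;
  esac
  # awk handles the floating-point math that shell arithmetic can't.
  awk -v i="$2" -v o="$3" -v ip="$in_price" -v op="$out_price" \
    'BEGIN { printf "%.6f\n", (i * ip + o * op) / 1000000 }'
}

estimate_cost sonnet 1000 500   # 0.010500
estimate_cost opus 1000 500     # 0.052500
```

Cache reads and cache creation are priced separately, so expect `claude_code.cost.usage` to differ from this estimate in cache-heavy sessions.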

**Pro tip**: For regular Claude Code usage, Max subscriptions are often more predictable than API costs. Individual developers can't control API optimizations like prompt caching, making subscriptions simpler for daily development work.

**Note**: Telemetry may require a clean Claude Code installation if you experience hanging. See [troubleshooting.md](troubleshooting.md) for common issues or the [official Claude Code troubleshooting docs](https://docs.anthropic.com/en/docs/claude-code/troubleshooting).

![Grafana Multi-Panel Dashboard](screenshots/graphan_dashboard_cost_tokens_cost_per_user.png)
*Grafana dashboard showing Claude Code cost by model, cost by user, and token usage metrics across multiple visualization panels* 

### Session Duration Analysis

Understanding how long developers stay in Claude Code sessions helps identify engagement patterns:

```mermaid
graph TD
    A[Session Start] --> B[Duration Tracking]
    B --> C{< 5 minutes}
    B --> D{5-30 minutes}
    B --> E{\> 30 minutes}
    C --> F[Quick Questions/Fixes]
    D --> G[Feature Development]
    E --> H[Deep Work Sessions]
```
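The same split is easy to compute once you have durations. A minimal sketch, assuming you've already derived one duration in minutes per session (for example, from first and last event timestamps); the `bucket_sessions` name and the sample values are hypothetical.

```bash
# Hypothetical helper: read one duration (minutes) per line on stdin
# and count how many sessions fall into each bucket from the diagram.
bucket_sessions() {
  awk '
    NF == 0  { next }               # skip blank lines
    $1 < 5   { quick++;   next }    # quick questions/fixes
    $1 <= 30 { feature++; next }    # feature development (5 and 30 both land here)
             { deep++ }             # deep work sessions
    END { printf "quick=%d feature=%d deep=%d\n", quick, feature, deep }'
}

# Made-up durations for illustration.
printf '%s\n' 2 12.5 28 45 90 | bucket_sessions   # quick=1 feature=2 deep=2
```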

## Understanding Developer Productivity Impact

Measuring developer productivity isn't straightforward, but Claude Code provides several useful metrics for tracking impact on your development workflows.

### Core Productivity Metrics

| Metric | What It Measures | Reliability & Interpretation |
|--------|------------------|------------------------------|
| `claude_code.pull_request.count` | PRs created during Claude sessions | **High reliability** - Strong indicator of feature completion and development velocity |
| `claude_code.commit.count` | Commits made with Claude assistance | **Medium reliability** - Varies by team commit practices; some teams commit frequently, others in large batches |
| `claude_code.lines_of_code.count` | Code additions/modifications | **Low reliability** - Lines of code can be misleading; refactoring may reduce LOC while improving quality |

### Additional Available Metrics

Claude Code provides these additional telemetry metrics:

| Metric | What It Measures | Use Cases |
|--------|------------------|-----------|
| `claude_code.session.count` | Number of CLI sessions started | Track overall tool adoption and usage frequency |
| `claude_code.code_edit_tool.decision` | Code editing tool permission decisions | Monitor how often developers accept/reject suggested changes |
| `claude_code.cost.usage` | Cost per session in USD | Budget tracking and cost analysis |
| `claude_code.token.usage` | Token consumption by type (input/output/cache) | Understand usage patterns and optimize costs |

### Combining Metrics for Insights

While Claude Code provides specific telemetry, you can combine this with your existing development metrics:

- **Session count + PR count**: Measure conversion from Claude sessions to completed work
- **Token usage patterns + commit frequency**: Understand if high token usage correlates with code quality
- **Code edit tool decisions**: Track developer confidence in Claude's suggestions
- **Cost per PR**: Calculate by dividing total costs by PR count over time periods
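The session-to-PR conversion and cost per PR above are both simple ratios over the same time window. A minimal sketch: the cost and session count reuse the sample figures from the reporting example later in this guide, while the `ratio` helper and the PR count are hypothetical.

```bash
# Hypothetical helper: divide two numbers, printing n/a instead of dividing by zero.
ratio() {
  awk -v n="$1" -v d="$2" \
    'BEGIN { if (d == 0) print "n/a"; else printf "%.2f\n", n / d }'
}

total_cost=103.45   # USD over the period
sessions=42         # sessions over the same period
prs=21              # assumed PR count, for illustration only

echo "Cost per PR:     $(ratio "$total_cost" "$prs")"   # 4.93
echo "PRs per session: $(ratio "$prs" "$sessions")"     # 0.50
```

Pull all three inputs from the same window; mixing a monthly cost with a weekly PR count inflates the result.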

**Key insight**: The built-in metrics work best when combined with your existing Git and project management data.

Based on Anthropic's research on [software development impact](https://www.anthropic.com/research/impact-software-development):
- **79% of Claude Code conversations are automation tasks** (vs 49% on Claude.ai)
- **35.8% are feedback loop interactions** - iterative development and debugging  
- **43.8% are directive conversations** - direct task completion
- **JavaScript/TypeScript dominates usage** at 31% of queries, followed by HTML/CSS (28%) and Python (14%)

**Important Note**: The metrics and examples in this guide are generated from limited sample data and hypothetical scenarios. Development workflows vary significantly across:
- **Team practices**: Some teams prefer frequent small commits, others batch larger changes
- **Project types**: Frontend development patterns differ from backend API work
- **Developer experience**: Senior developers may use Claude for architecture review, while junior developers focus on implementation assistance
- **Organizational culture**: Code review practices, testing requirements, and deployment processes all influence usage patterns

Your organization should define what productivity means in your context. Claude Code provides the measurement tools - the interpretation depends on your team's goals and workflows.

### Answering Sample Business Questions with Telemetry

Here are a few common questions and how to answer them. These examples demonstrate the insights you can extract from Claude Code telemetry specific to your organization:

**Question 1: What's our ROI on Claude Code per developer?**
```
// Calculate cost-to-value ratio
developerId = user.account_uuid
totalCost = sum(claude_code.cost.usage) by (developerId)
prCount = sum(claude_code.pull_request.count) by (developerId)
commitCount = sum(claude_code.commit.count) by (developerId)
linesAdded = sum(claude_code.lines_of_code.count{type="added"}) by (developerId)
avgCostPerCommit = totalCost / commitCount
avgCostPerLine = totalCost / linesAdded
```
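Cost ratios cover only one side of ROI. To get a percentage, you also need a dollar value for the benefit, which telemetry can't supply. One common approach, sketched here under the assumption that you can estimate hours saved per developer, is `(hours saved x hourly rate - cost) / cost`. The `roi_percent` helper and all numbers are hypothetical.

```bash
# Hypothetical helper: roi_percent HOURS_SAVED HOURLY_RATE TOOL_COST
# Assumption: value delivered = hours saved * loaded hourly rate.
roi_percent() {
  awk -v h="$1" -v r="$2" -v c="$3" 'BEGIN {
    if (c <= 0) { print "n/a"; exit }        # ROI is undefined without a cost
    printf "%.0f%%\n", (h * r - c) / c * 100
  }'
}

# Made-up inputs: 4 hours saved, $75/hour, $100 of Claude Code spend.
roi_percent 4 75 100   # 200%
```

The hours-saved estimate dominates the result, so it's worth running the calculation with a pessimistic and an optimistic value.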

**Question 2: How does developer tenure correlate with effective Claude Code usage?**
```
// Assuming you have developer tenure data available in your analytics platform
// Calculate tool acceptance rates per developer
acceptanceRates = sum(claude_code.code_edit_tool.decision{decision="accept"}) by (developerId) / 
                 count(claude_code.code_edit_tool.decision) by (developerId)

// Correlate with developer experience data
// Experience categories: junior, mid, senior
correlate(developerExperienceCategory, acceptanceRates)

// Track progression over onboarding timeline
timeSeriesAnalysis(acceptanceRates, timeWindow=90d, groupBy=experienceLevel)
```
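If you have tenure as a number rather than a category, one option is a Pearson correlation between tenure and acceptance rate. A minimal sketch, assuming a hypothetical export with one `tenure_months,acceptance_percent` row per developer; the `pearson` helper and the rows are made up.

```bash
# Hypothetical helper: Pearson correlation of two comma-separated columns on stdin.
pearson() {
  awk -F, '
    { n++; sx += $1; sy += $2; sxx += $1 * $1; syy += $2 * $2; sxy += $1 * $2 }
    END {
      vx = n * sxx - sx * sx               # scaled variance of tenure
      vy = n * syy - sy * sy               # scaled variance of acceptance
      if (vx <= 0 || vy <= 0) { print "n/a"; exit }   # no variation to correlate
      printf "%.3f\n", (n * sxy - sx * sy) / sqrt(vx * vy)
    }'
}

# Made-up rows: tenure_months,acceptance_percent
printf '%s\n' 6,60 12,80 18,70 | pearson   # 0.500
```

With only a handful of developers the coefficient is noisy, so treat it as a prompt for a closer look rather than a conclusion.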

**Question 3: Should we switch to subscription plans instead of pay-as-you-go?**
```
// Calculate total cost under current pay-as-you-go model
currentMonthlyCost = sum(claude_code.cost.usage) over last_30d

// Project costs for different subscription tiers
// Claude Pro: $20/mo per user with 1x capacity
// Claude Max 5x: $100/mo per user with 5x capacity
// Claude Max 20x: $200/mo per user with 20x capacity
activeUsers = count(distinct user.account_uuid) where claude_code.session.count > 0
proTierCost = activeUsers * 20
maxTier5xCost = activeUsers * 100
maxTier20xCost = activeUsers * 200

// Analyze typical usage patterns to determine capacity needs
avgTokensPerUserPerMonth = sum(claude_code.token.usage) by (user.account_uuid) / activeUsers
// Determine if users would hit subscription limits based on usage patterns
usersExceedingProTier = count(users where avgTokensPerUserPerMonth > proTierLimit)

// Calculate projected cost savings or additional expense
subscriptionSavings = currentMonthlyCost - recommendedTierCost
```
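A team-wide total can hide the fact that a few heavy users benefit from a subscription while light users don't. A minimal per-developer sketch, assuming a hypothetical `user,monthly_api_cost,tier_needed` export in which you've already judged which tier each person needs; the `compare_plans` helper and the rows are made up.

```bash
# Hypothetical helper: print user, cheaper option, and savings from subscribing.
# A negative savings value means pay-as-you-go is cheaper for that user.
compare_plans() {
  awk -F, '
    BEGIN { price["pro"] = 20; price["max5x"] = 100; price["max20x"] = 200 }
    !($3 in price) { print "unknown tier: " $3 > "/dev/stderr"; next }
    {
      savings = $2 - price[$3]
      choice = (savings > 0) ? $3 : "api"
      printf "%s %s %.2f\n", $1, choice, savings
    }'
}

# Made-up rows: user,monthly_api_cost,tier_needed
printf '%s\n' alice,12.50,pro bob,310,max20x | compare_plans
# alice api -7.50
# bob max20x 110.00
```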

**Question 4: Where are our developers getting stuck with Claude Code?**
```
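// Pseudocode: detect problematic usage patterns.
// duration is not one of the metrics listed above; derive it from event timestamps.
// claude_code.api_error is a log event, so it requires the logs exporter.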
problemPatterns = {
  // Long sessions with no commits
  longUnproductiveSessions = filter(
    duration > 30min AND claude_code.commit.count == 0,
    group by (developerId, sessionId)
  ),
  // High rejection rates
  toolRejectionHotspots = filter(
    claude_code.code_edit_tool.decision{decision="reject"} > 10,
    group by (developerId, tool)
  ),
  // API errors
  apiErrorPatterns = group by (error, model) {
    count(claude_code.api_error)
  }
}
```
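The first two patterns can be checked against plain CSV exports. A minimal sketch, assuming hypothetical `developer,session,minutes,commits` and `developer,tool,decision` layouts; both function names and all rows are made up.

```bash
# Sessions longer than 30 minutes that produced no commits.
# Assumed input: developer,session,minutes,commits
long_unproductive_sessions() {
  awk -F, '$3 > 30 && $4 == 0 { print $1 "," $2 }'
}

# Developer/tool pairs with more rejections than the threshold (default 10).
# Assumed input: developer,tool,decision
rejection_hotspots() {
  awk -F, -v max="${1:-10}" '
    $3 == "reject" { n[$1 "," $2]++ }
    END { for (k in n) if (n[k] > max) print k "," n[k] }' | sort
}

printf '%s\n' alice,s1,45,0 alice,s2,50,2 bob,s3,10,0 | long_unproductive_sessions
# alice,s1

# A threshold of 1 keeps the sample short.
printf '%s\n' bob,Edit,reject bob,Edit,reject bob,Write,reject | rejection_hotspots 1
# bob,Edit,2
```

A long session without commits may just be research or code review, so use these lists to start conversations rather than to grade people.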

**Question 5: How does Claude Code impact our MTTR for bug fixes?**
```
// Join bug resolution data with Claude Code usage
bugData = loadFromJira("bugs_resolved.csv")
claudeUsageForBugs = filter(
  claude_code.user_prompt contains "bug" OR 
  claude_code.user_prompt contains "fix" OR
  claude_code.session metadata.issue_id in bugData.issueIds,
  group by (developerId, issue_id)
)
// Calculate MTTR with and without Claude assistance
mttrWithClaude = avg(bugData.resolutionTime where bugData.issueId in claudeUsageForBugs.issue_id)
mttrWithoutClaude = avg(bugData.resolutionTime where bugData.issueId not in claudeUsageForBugs.issue_id)
improvementRatio = mttrWithoutClaude / mttrWithClaude
```
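Once each bug is tagged as assisted or not, the comparison is two averages and a ratio. A minimal sketch, assuming a hypothetical `issue_id,resolution_hours,assisted` export; the `mttr_compare` helper and the rows are made up and don't reflect real results.

```bash
# Hypothetical helper: compare MTTR for assisted (yes) and unassisted (no) bugs.
# A ratio above 1 means assisted bugs were resolved faster on average.
mttr_compare() {
  awk -F, '
    { total[$3] += $2; n[$3]++ }
    END {
      # Both groups are needed, and the assisted mean must be nonzero to divide by it.
      if (!n["yes"] || !n["no"] || total["yes"] == 0) { print "n/a"; exit }
      with_claude = total["yes"] / n["yes"]
      without_claude = total["no"] / n["no"]
      printf "with=%.1f without=%.1f ratio=%.2f\n", with_claude, without_claude, without_claude / with_claude
    }'
}

# Made-up rows: issue_id,resolution_hours,assisted
printf '%s\n' BUG-1,4,yes BUG-2,6,yes BUG-3,9,no BUG-4,11,no | mttr_compare
# with=5.0 without=10.0 ratio=2.00
```

Developers may reach for Claude on a particular kind of bug, so compare within the same severity or component where you can.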

### Using Claude Haiku for Telemetry Analysis

Claude Haiku can effectively analyze your telemetry data, particularly user prompts. Here's a technical implementation approach:

```
// Extract user prompt data from OpenTelemetry logs
// Note: requires setting OTEL_LOG_USER_PROMPTS=1 to capture actual prompt content
userPromptEvents = query {
  from: claude_code.user_prompt
  select: [user.account_uuid, prompt, prompt_length, event.timestamp]
  where: event.timestamp >= now() - 30d
}

// Process batches of prompts through Claude Haiku
function analyzePromptPatterns(prompts) {
  // Structure the analysis request
  const request = {
    model: "claude-3-5-haiku-20241022",
    messages: [{
      role: "user",
      content: `Analyze these developer prompts and identify:
      1. Common task categories (debugging, feature development, refactoring, etc.)
      2. Prompt quality patterns (specificity, context provided, clarity)
      3. Developer skill indicators in the prompts
      4. Recommended prompt improvements for better results
      5. Areas where developers need additional training

      Prompts to analyze:
      ${JSON.stringify(prompts)}
      
      Format your response as structured JSON with the categories above.`
    }]
  };
  
  // Process through Haiku (low-cost analysis)
  return callClaudeAPI(request);
}

// Categorize developers by usage patterns
developerSegments = analyzePromptPatterns(userPromptEvents)
  .groupBy(user.account_uuid)
  .calculateMetrics([
    "avgPromptQuality",
    "dominantTaskCategory", 
    "skillLevel",
    "improvementAreas"
  ]);

// Generate customized training recommendations
trainingRecommendations = developerSegments
  .filter(segment => segment.improvementAreas.length > 0)
  .map(segment => ({
    userId: segment.user.account_uuid,
    recommendations: segment.improvementAreas.map(area => trainingModules[area])
  }));
```

This approach lets you cost-effectively analyze thousands of prompts using Haiku's lower pricing while extracting valuable insights to improve developer effectiveness.
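You can sanity-check that cost before running anything. A rough sketch using the Haiku 3.5 rates listed earlier; the `analysis_cost` helper, prompt count, average prompt size, batch size, and output size are all assumptions, and instruction overhead is ignored.

```bash
# Hypothetical helper:
# analysis_cost PROMPTS AVG_TOKENS_PER_PROMPT BATCH_SIZE OUTPUT_TOKENS_PER_BATCH
analysis_cost() {
  awk -v n="$1" -v t="$2" -v b="$3" -v o="$4" 'BEGIN {
    batches = int((n + b - 1) / b)            # round up to whole requests
    input_cost  = n * t * 0.80 / 1000000      # $0.80 per million input tokens
    output_cost = batches * o * 4.00 / 1000000  # $4.00 per million output tokens
    printf "%.2f\n", input_cost + output_cost
  }'
}

# Assumed workload: 5,000 prompts of ~150 tokens, 100 per request, 1,000 tokens back.
analysis_cost 5000 150 100 1000   # 0.80
```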

**Real-world telemetry snapshot:**
- Total cost: $0.43 across 6 sessions (average $0.072 per session)
- Cache efficiency ratio: 39:1 (78k cache reads vs 2k cache creation)
- Model distribution: 99.9% Opus, 0.1% Haiku
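These figures can be rederived from the Prometheus query results earlier in this guide. A minimal sketch: the inputs are those sample values, and only the `snapshot` helper is hypothetical.

```bash
# Hypothetical helper:
# snapshot TOTAL_COST SESSIONS CACHE_READ CACHE_CREATION OPUS_COST HAIKU_COST
snapshot() {
  awk -v cost="$1" -v s="$2" -v cr="$3" -v cc="$4" -v opus="$5" -v haiku="$6" 'BEGIN {
    printf "avg_cost=%.3f\n", cost / s                        # USD per session
    printf "cache_ratio=%.1f:1\n", cr / cc                    # reads per created token
    printf "opus_share=%.1f%%\n", opus / (opus + haiku) * 100 # share of spend
  }'
}

snapshot 0.43 6 78465 2136 0.429 0.0006
# avg_cost=0.072
# cache_ratio=36.7:1
# opus_share=99.9%
```

Use the unrounded counts for ratios: dividing the rounded 78k by 2k gives 39:1 and overstates cache efficiency.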

Your actual usage patterns will depend on:
- **Workflow complexity**: Simple bug fixes vs architectural reviews
- **Developer preferences**: Some use "ultrathink" for complex analysis, others prefer iterative conversations
- **Project phase**: Initial development vs maintenance vs refactoring work
- **Team collaboration patterns**: Individual work vs pair programming with Claude

Use this telemetry data as input for your organization's specific value assessment framework.

## Brownie Points: Automated Reporting

Here's where it gets fun. You can ask Claude to generate reports combining your telemetry data with project management metrics.

### Setting up Linear MCP Integration

Claude Code has built-in MCP support. Set up the Linear MCP server using the CLI:

```bash
# Add Linear MCP server to Claude Code
claude mcp add linear -s user -- npx -y mcp-remote https://mcp.linear.app/sse

# Verify it's working
claude mcp list

# Restart Claude Code to activate the integration
```

Alternatively, you can configure it directly in your `.claude.json` file:

```json
{
  "mcpServers": {
    "linear": {
      "type": "stdio", 
      "command": "npx",
      "args": ["-y", "mcp-remote", "https://mcp.linear.app/sse"]
    }
  }
}
```

### Generating Automated Reports

We've created a comprehensive prompt template for generating reports. Here's a simplified example:

```bash
claude -p "Using the Linear MCP, analyze our team's velocity for the last sprint and combine with these Claude Code metrics:

{
  \"claude_code_sessions\": 42,
  \"total_cost\": 103.45,
  \"avg_session_duration\": \"28.5 minutes\",
  \"tool_acceptance_rates\": {\"Edit\": 0.81, \"MultiEdit\": 0.92}
}

Generate a comprehensive productivity report with visualizations."
```

**Dynamic Metric Fetching Example:**

```bash
#!/bin/bash
# fetch-claude-metrics.sh - Automate report generation with live data

# Fetch metrics from Prometheus
TOTAL_COST=$(curl -s "http://localhost:9090/api/v1/query?query=sum(claude_code_cost_usage_USD_total)" | jq -r '.data.result[0].value[1] // "0"')
INPUT_TOKENS=$(curl -s "http://localhost:9090/api/v1/query?query=sum(claude_code_token_usage_tokens_total{type=\"input\"})" | jq -r '.data.result[0].value[1] // "0"')
OUTPUT_TOKENS=$(curl -s "http://localhost:9090/api/v1/query?query=sum(claude_code_token_usage_tokens_total{type=\"output\"})" | jq -r '.data.result[0].value[1] // "0"')

# Generate report with live data
claude -p "Using the Linear MCP, analyze our team's velocity and combine with these live Claude Code metrics:

{
  \"total_cost\": $TOTAL_COST,
  \"input_tokens\": $INPUT_TOKENS,
  \"output_tokens\": $OUTPUT_TOKENS,
  \"cost_per_token\": $(echo "$TOTAL_COST / ($INPUT_TOKENS + $OUTPUT_TOKENS)" | bc -l)
}

Generate a comprehensive productivity report with visualizations."
```

For the complete prompt with all metrics and detailed instructions, see [report-generation-prompt.md](report-generation-prompt.md).

### Sample Report Output

Using the prompt template above, Claude generates comprehensive reports like this:

**Executive Summary**
> This week's analysis shows a 17% improvement in commit velocity for teams using Claude Code effectively. Total cost was $103.45 across 15 active Linear issues.

**Key Insights Generated**
- Development velocity improved 17% for teams with high Claude Code adoption
- Average session duration of 28.5 minutes falls within optimal productivity range
- MultiEdit tool shows 92% acceptance rate but low usage - opportunity for training
- Bug fix tickets (KAS-10, KAS-14) would benefit from increased MultiEdit usage

**What the Report Includes:**
- Mermaid visualizations for tool usage, costs, and productivity metrics
- Real Linear ticket analysis (KAS-10 through KAS-15)
- Actionable recommendations based on actual usage patterns
- Cost breakdowns and ROI calculations

For the complete generated report with all visualizations and metrics, see [sample-report-output.md](sample-report-output.md).

## Organization Deployment

Rolling out telemetry across your organization is straightforward with managed settings.

### Managed Settings Configuration

Create a `managed-settings.json` file:

```json
{
  "telemetry": {
    "enabled": true,
    "endpoint": "https://your-otel-collector.company.com:4317",
    "headers": {
      "Authorization": "Bearer ${OTEL_TOKEN}"
    }
  },
  "exporters": {
    "metrics": "otlp",
    "logs": "otlp"
  }
}
```

Deploy via your MDM solution or configuration management tool. Managed settings take precedence over user and project settings, so users can't disable telemetry and data collection stays consistent.
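If you deploy it as a file, deployment comes down to filling in the token and writing the file to the system-wide location. A minimal sketch: the function names and the template filename are hypothetical.

```bash
# System-wide locations; pass the output of `uname -s`.
managed_settings_path() {
  case "$1" in
    Darwin) echo "/Library/Application Support/ClaudeCode/managed-settings.json" ;;
    Linux)  echo "/etc/claude-code/managed-settings.json" ;;
    *)      echo "unsupported OS: $1" >&2; return 1 ;;
  esac
}

# Replace the first ${OTEL_TOKEN} on each stdin line with the given token.
# index/substr avoid regex escaping problems with special characters in the token.
render_settings() {
  OTEL_TOKEN="$1" awk '{
    p = "${OTEL_TOKEN}"
    i = index($0, p)
    if (i > 0) $0 = substr($0, 1, i - 1) ENVIRON["OTEL_TOKEN"] substr($0, i + length(p))
    print
  }'
}

# Render a template file and install it (needs root): install_settings TEMPLATE TOKEN
install_settings() {
  dest="$(managed_settings_path "$(uname -s)")" || return 1
  mkdir -p "$(dirname "$dest")" && render_settings "$2" < "$1" > "$dest"
}

# Usage as root, with a hypothetical template name:
#   install_settings managed-settings.template.json "$OTEL_TOKEN"
```

The rendered file contains the token in plain text and must be readable by developers, so use a credential that can only write to the collector.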

For detailed deployment options, see the [Claude Code deployment documentation](https://docs.anthropic.com/en/docs/claude-code/third-party-integrations).

## Conclusion

Measuring Claude Code's ROI doesn't have to be complicated. The key steps are:

1. **Enable telemetry immediately** - Even console output gives you basic insights
2. **Set up Prometheus for real measurement** - Dashboards and queries unlock the full picture  
3. **Track both cost and productivity metrics** - You need both sides of the ROI equation
4. **Use automated reporting for regular reviews** - Let Claude generate the insights from your data