# Claude Code ROI Report Generation Prompt

Use this prompt with Claude Code's Linear MCP integration to generate productivity reports that combine Linear velocity data with Claude Code usage and cost metrics.

## Prerequisites

Make sure the Linear MCP server is registered with Claude Code:

```bash
claude mcp add linear -s user -- npx -y mcp-remote https://mcp.linear.app/sse
```
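
To confirm the registration before requesting a report, you can look for the server in the output of `claude mcp list`. This is a minimal sketch: the helper name `has_mcp_server` is hypothetical.

```bash
#!/bin/bash

# Hypothetical helper: reads a server listing on stdin and succeeds
# if the given name appears in it.
has_mcp_server() {
  grep -qw "$1"
}

if claude mcp list 2>/dev/null | has_mcp_server linear; then
  echo "Linear MCP server is registered"
else
  echo "Linear MCP server not found" >&2
fi
```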

## Report Generation Command

```bash
claude -p "Using the Linear MCP, analyze our team's velocity for the last sprint and combine with these Claude Code metrics:

{
  \"claude_code_sessions\": 42,
  \"total_cost\": 103.45,
  \"pull_requests\": 23,
  \"avg_session_duration\": \"28.5 minutes\",
  \"top_users\": [\"alice@company.com\", \"bob@company.com\"],
  \"cost_per_pr\": 4.50,
  \"token_usage\": {
    \"input_tokens\": 3245670,
    \"output_tokens\": 2156780,
    \"input_cost\": 32.46,
    \"output_cost\": 70.99
  },
  \"tool_usage\": {
    \"Edit\": 356,
    \"MultiEdit\": 128,
    \"Write\": 73,
    \"Read\": 892,
    \"Bash\": 204
  },
  \"tool_acceptance_rates\": {
    \"Edit\": 0.81,
    \"MultiEdit\": 0.92,
    \"Write\": 0.65
  }
}

Generate a comprehensive productivity report that includes:
1. Executive summary with velocity improvements
2. Usage patterns and engagement metrics
3. Linear issue completion metrics (use actual Linear data)
4. Cost analysis with visualizations
5. Actionable insights based on tool usage patterns
6. Productivity comparison (before/after Claude Code)
7. Recommendations for optimization

Use Mermaid diagrams for visualizations. Reference specific Linear ticket IDs where relevant."
```
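
Two fields in the JSON appear to be derived from the others: `cost_per_pr` matches `total_cost` divided by `pull_requests`, and `total_cost` matches `input_cost` plus `output_cost`. A small sketch for recomputing them when you substitute your own numbers, assuming those relationships also hold for your data (the helper names are hypothetical):

```bash
#!/bin/bash

# Hypothetical helper: total cost / number of PRs, rounded to two decimals.
# Fails instead of dividing by zero when no PRs were recorded.
cost_per_pr() {
  LC_ALL=C awk -v cost="$1" -v prs="$2" \
    'BEGIN { if (prs == 0) exit 1; printf "%.2f\n", cost / prs }'
}

# Hypothetical helper. Assumption: total cost = input cost + output cost.
total_cost() {
  LC_ALL=C awk -v input="$1" -v output="$2" \
    'BEGIN { printf "%.2f\n", input + output }'
}

total_cost 32.46 70.99   # prints 103.45
cost_per_pr 103.45 23    # prints 4.50
```

`awk` handles the arithmetic here because Bash's built-in `$(( ))` only supports integers.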

## Sample Output

An example of the report this prompt produces is available in [sample-report-output.md](sample-report-output.md).
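
`claude -p` prints its response to standard output, so keeping your own reports means writing that output to a file. One possible approach is a date-stamped file per run; the `save_report` helper, the default `reports` directory, and the file name pattern are all assumptions for illustration.

```bash
#!/bin/bash

# Hypothetical helper: writes stdin to <dir>/roi-report-YYYY-MM-DD.md
# and prints the path. The directory and naming scheme are assumptions.
save_report() {
  local dir="${1:-reports}"
  local out
  out="$dir/roi-report-$(date +%F).md"
  mkdir -p "$dir" || return 1
  cat > "$out" || return 1
  echo "$out"
}
```

Pipe the report command into it, for example `claude -p "..." | save_report reports`. A second run on the same day overwrites the first file.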

## Customization Tips

- Replace the sample values in the metrics JSON with your actual telemetry data
- Add team-specific context in the prompt
- Request specific time periods (e.g., "for June 1-7, 2025")
- Include additional metrics like error rates or deployment frequency
- Ask for comparisons with previous periods
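
These tips are easier to apply if the prompt is assembled from parts. A minimal sketch, assuming the metrics are stored in a plain JSON file; the `build_prompt` helper and its arguments are hypothetical, and the list of report sections is shortened to a single closing instruction.

```bash
#!/bin/bash

# Hypothetical helper: prints a report prompt built from
#   $1: path to a metrics JSON file (assumed to exist)
#   $2: time period phrase, e.g. "for June 1-7, 2025"
#   $3: optional team-specific context
build_prompt() {
  local metrics_file="$1" period="$2" context="${3:-}"
  local metrics
  metrics=$(cat "$metrics_file") || return 1

  cat <<EOF
Using the Linear MCP, analyze our team's velocity ${period} and combine it with these Claude Code metrics:

${metrics}

${context}

Generate a productivity report and compare it with the previous period.
EOF
}
```

Call it as `claude -p "$(build_prompt metrics.json "for June 1-7, 2025" "Focus on the backend team.")"`, where `metrics.json` and the context sentence are placeholders. Reading the JSON from a file also removes the need to escape each double quote as `\"`.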

## Automation

For weekly automated reports, create a script:

```bash
#!/bin/bash
# weekly-report.sh

# Gather metrics from Prometheus
METRICS=$(curl -s "http://localhost:9090/api/v1/query?query=..." | jq '...')

# Generate report
claude -p "Using the Linear MCP, analyze our team's velocity... $METRICS ..."
```
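
The metrics-gathering step depends on your setup, but it might look like the sketch below, which runs instant queries against the Prometheus HTTP API and assembles the results into JSON. The helper names and the metric names (`example_cost_total`, `example_pull_requests_total`) are hypothetical stand-ins for whatever your telemetry exports, and each query is assumed to return a single aggregated series.

```bash
#!/bin/bash

PROM_URL="${PROM_URL:-http://localhost:9090}"

# Hypothetical helper: runs an instant query and prints the value of the
# first series. Fails if the request fails or the result set is empty.
prom_value() {
  local response
  response=$(curl -fsS -G "$PROM_URL/api/v1/query" \
    --data-urlencode "query=$1") || return 1
  # Each sample is a [timestamp, "value"] pair; index 1 holds the value
  jq -er '.data.result[0].value[1]' <<<"$response"
}

# Hypothetical helper: builds a metrics object covering the last 7 days.
# Assumption: both metric names are placeholders for your own counters.
build_metrics() {
  local cost prs
  cost=$(prom_value 'sum(increase(example_cost_total[7d]))') || return 1
  prs=$(prom_value 'sum(increase(example_pull_requests_total[7d]))') || return 1
  jq -n --argjson cost "$cost" --argjson prs "$prs" \
    '{total_cost: $cost, pull_requests: $prs}'
}
```

With these helpers in the script, the gathering step becomes `METRICS=$(build_metrics)`. `--data-urlencode` escapes the brackets and parentheses in PromQL, and `increase()` extrapolates over the window, so counts can come back fractional and may need rounding.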