# Claude Code Troubleshooting Guide

Quick solutions for common Claude Code issues related to telemetry and ROI measurement.

## Telemetry Issues

### Telemetry Not Working

**Problem**: Metrics do not appear in Prometheus or Grafana after setup.

**Solutions**:
1. Enable telemetry in the shell you launch Claude Code from:
   ```bash
   export CLAUDE_CODE_ENABLE_TELEMETRY=1
   ```

2. Test with console output first:
   ```bash
   export OTEL_METRICS_EXPORTER=console
   export OTEL_METRIC_EXPORT_INTERVAL=1000
   claude -p "test"
   ```
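   You should see metric output in the console. If you do, Claude Code is emitting metrics, and the problem is likely in the export path to the collector.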

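3. Check that your OTLP endpoint is reachable. Port 4317 is the default OTLP gRPC port, so `curl` may report a protocol error even when the collector is up; look for a `Connected to` line rather than a clean HTTP response: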
   ```bash
   curl -v http://localhost:4317
   ```

4. Verify all required environment variables (if you ran the console test in step 2, set `OTEL_METRICS_EXPORTER` back to `otlp` first):
   ```bash
   echo "$CLAUDE_CODE_ENABLE_TELEMETRY"  # Should be 1
   echo "$OTEL_METRICS_EXPORTER"         # Should be otlp
   echo "$OTEL_EXPORTER_OTLP_ENDPOINT"   # Should be your collector endpoint
   ```
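
The variable check above can be scripted so mismatches stand out. This is a minimal sketch: `check_telemetry_env` is a hypothetical helper name, and it assumes `OTEL_METRICS_EXPORTER` should be exactly `otlp`.

```bash
# Hypothetical helper: print each telemetry variable that looks wrong.
# Returns 0 when all three checks pass, 1 otherwise.
check_telemetry_env() {
  local failed=0

  if [ "${CLAUDE_CODE_ENABLE_TELEMETRY:-}" != "1" ]; then
    echo "CLAUDE_CODE_ENABLE_TELEMETRY should be 1"
    failed=1
  fi

  # Assumption: a single exporter named otlp; this catches a leftover "console"
  if [ "${OTEL_METRICS_EXPORTER:-}" != "otlp" ]; then
    echo "OTEL_METRICS_EXPORTER should be otlp"
    failed=1
  fi

  # Only checks that an endpoint is set, not that it is reachable
  if [ -z "${OTEL_EXPORTER_OTLP_ENDPOINT:-}" ]; then
    echo "OTEL_EXPORTER_OTLP_ENDPOINT is not set"
    failed=1
  fi

  if [ "$failed" -eq 0 ]; then
    echo "telemetry environment looks OK"
  fi
  return "$failed"
}

check_telemetry_env || echo "fix the variables listed above, then retry"
```

Run it in the same shell that launches `claude`, since variables exported in another terminal do not carry over.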

### Claude Code Hanging After Enabling Telemetry

**Problem**: Claude Code becomes unresponsive after enabling telemetry.

**Solutions**:
1. Try a clean installation:
   ```bash
   npm uninstall -g @anthropic-ai/claude-code
   npm install -g @anthropic-ai/claude-code
   ```

2. Clear the Claude Code cache and config. This deletes everything in the directory, including `auth.json`, so expect to log in again:
   ```bash
   rm -rf ~/.config/claude-code/
   ```

3. Restart Claude Code with a fresh configuration
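
If you would rather not delete the config outright in step 2, one option is to move it aside so it can be restored later. This is a minimal sketch: `backup_config` is a hypothetical helper, and the `.bak.<timestamp>` suffix is an arbitrary choice.

```bash
# Hypothetical helper: rename a directory instead of deleting it.
# Prints the backup path on success.
backup_config() {
  local dir="${1%/}"  # strip a trailing slash so the suffix attaches cleanly

  if [ ! -d "$dir" ]; then
    echo "nothing to back up at $dir"
    return 0
  fi

  # Assumption: a timestamp suffix is unique enough for manual use
  local backup="$dir.bak.$(date +%Y%m%d%H%M%S)"
  mv "$dir" "$backup" && echo "$backup"
}

# Usage:
#   backup_config ~/.config/claude-code/
```

If the hang persists with a fresh config, the old config was probably not the cause, and you can `mv` the backup back into place.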

## Installation Issues

### Permission Errors on Linux

**Problem**: `npm install -g` fails with permission errors.

**Solution**: Create a user-writable npm prefix:
```bash
# Save existing global packages
npm list -g --depth=0 > ~/npm-global-packages.txt

# Create user directory for npm
mkdir -p ~/.npm-global
npm config set prefix ~/.npm-global

# Add to PATH (use ~/.zshrc for zsh)
echo 'export PATH=~/.npm-global/bin:$PATH' >> ~/.bashrc
source ~/.bashrc

# Install Claude Code
npm install -g @anthropic-ai/claude-code
```
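
Packages installed under the old prefix are not moved to the new one, which is where the saved list comes in. This sketch extracts package names from that file; `list_saved_packages` is a hypothetical helper, and it assumes the usual `npm list` tree layout (a path on the first line, then a tree marker followed by `name@version`).

```bash
# Hypothetical helper: print package names from saved `npm list -g --depth=0` output.
list_saved_packages() {
  # Assumption: field 1 is the tree marker and field 2 is name@version
  awk 'NR > 1 && $2 ~ /.@/ {
    name = $2
    sub(/@[^@]*$/, "", name)       # drop the trailing @version, keep any @scope/
    if (name != "npm") print name  # skip npm itself
  }' "$1"
}

# Usage: review the list, then reinstall under the new prefix
#   list_saved_packages ~/npm-global-packages.txt
#   list_saved_packages ~/npm-global-packages.txt | xargs -r npm install -g
```

Dropping the version installs the latest release of each package; remove the `sub` line to pin the saved versions instead (the `npm` filter then needs adjusting).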

### Auto-Update Failures

**Problem**: Claude Code can't update automatically.

**Solutions**:
1. Follow the npm permission fix above
2. Alternatively, disable the auto-updater for the current shell session:
   ```bash
   export DISABLE_AUTOUPDATER=1
   ```
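
An `export` typed at the prompt is lost when the terminal closes. To keep the setting, one approach is to append it to your shell startup file. In this sketch, `persist_line` is a hypothetical helper and `~/.bashrc` is assumed to be the right file (use `~/.zshrc` for zsh).

```bash
# Hypothetical helper: append a line to a file only if it is not already there.
persist_line() {
  local line="$1" file="$2"
  touch "$file"

  # -x matches the whole line, -F treats it as a literal string
  if grep -qxF -- "$line" "$file"; then
    return 0
  fi

  # Add a newline first if the file does not already end with one
  if [ -n "$(tail -c 1 "$file")" ]; then
    echo >> "$file"
  fi
  printf '%s\n' "$line" >> "$file"
}

# Usage (assumes bash reads ~/.bashrc on startup):
#   persist_line 'export DISABLE_AUTOUPDATER=1' ~/.bashrc
```

Running it twice leaves a single copy of the line.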

## Authentication Issues

### Repeated Login Prompts or Failures

**Problem**: Repeated authentication prompts or login failures.

**Solutions**:
1. Force a clean logout and login:
   ```bash
   claude /logout
   # Close terminal
   # Open new terminal
   claude
   ```

2. If issues persist, clear auth data:
   ```bash
   rm -rf ~/.config/claude-code/auth.json
   claude
   ```

## Performance Issues

### High Memory Usage with Large Codebases

**Problem**: Claude Code consumes excessive memory when working in a large codebase.

**Solutions**:
1. Use `/compact` regularly to reduce context size
2. Close and restart Claude Code between major tasks
3. Add dependency and build directories to `.gitignore`:
   ```gitignore
   node_modules/
   dist/
   build/
   .next/
   ```
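
To find other candidates for `.gitignore`, it can help to list the largest directories Git does not ignore yet. This is a minimal sketch: `unignored_dirs_by_size` is a hypothetical helper, and it assumes you run it from the root of a Git repository.

```bash
# Hypothetical helper: list top-level directories Git does not ignore,
# largest first, with sizes in kilobytes.
# Assumption: the current directory is the repository root.
unignored_dirs_by_size() {
  local dir
  for dir in */ .[!.]*/; do
    [ -d "$dir" ] || continue  # skip globs that matched nothing
    dir="${dir%/}"
    if [ "$dir" = ".git" ]; then
      continue
    fi
    # check-ignore exits 0 when the path is ignored
    git check-ignore -q -- "$dir" || du -sk -- "$dir"
  done | sort -rn
}

# Usage:
#   unignored_dirs_by_size | head
```

Generated output near the top of the list is usually worth ignoring; source directories are not.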

### Commands Hanging or Freezing

**Problem**: Claude Code becomes unresponsive during operations.

**Solutions**:
1. Press `Ctrl+C` to cancel the current operation
2. If Claude Code is still unresponsive, close the terminal and restart it
3. If the `Esc` key does not work in a JetBrains IDE terminal (IntelliJ, PyCharm):
   - Go to Settings → Tools → Terminal
   - Click "Configure terminal keybindings"
   - Remove the "Switch focus to Editor" shortcut so the IDE no longer intercepts `Esc`
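
When `Ctrl+C` has no effect, stopping the process from a second terminal may avoid closing the first one. This sketch asks the process to exit and forces it only after a grace period; `stop_process` is a hypothetical helper, and both the 5-second wait and the `claude` search pattern are assumptions.

```bash
# Hypothetical helper: send SIGTERM, then SIGKILL if the process lingers.
stop_process() {
  local pid="$1" i

  # Nothing to do if the process is gone or cannot be signaled
  kill -TERM "$pid" 2>/dev/null || return 0

  # Assumption: 5 seconds is enough for a clean exit
  for i in 1 2 3 4 5; do
    kill -0 "$pid" 2>/dev/null || return 0  # signal 0 only tests for existence
    sleep 1
  done

  kill -KILL "$pid" 2>/dev/null || true
}

# Usage (assumes the command line contains "claude"):
#   pgrep -fl claude     # find the PID
#   stop_process <pid>
```

Check the `pgrep` output before picking a PID, since other processes may match the same pattern.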

## Common Metric Collection Issues

### No Metrics in Prometheus

**Problem**: Prometheus shows no data despite telemetry being enabled.

**Solutions**:
1. Check that the Docker containers are running:
   ```bash
   docker-compose ps
   ```

2. Verify Prometheus can reach the OTEL collector:
   ```bash
   curl http://localhost:8888/metrics
   ```

3. Check that no firewall rule blocks port 4317
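
A plain TCP connection test can show which part of the pipeline is unreachable. This is a minimal sketch: `report_ports` is a hypothetical helper, and it assumes bash's `/dev/tcp` support, the GNU coreutils `timeout` command, and that all three services are published on `localhost`.

```bash
# Hypothetical helper: report whether each TCP port accepts a connection.
# Assumption: bash with /dev/tcp support and GNU `timeout` are available.
report_ports() {
  local host="$1" port
  shift
  for port in "$@"; do
    # Opening /dev/tcp/HOST/PORT makes bash attempt a TCP connection
    if timeout 3 bash -c 'exec 3<>"/dev/tcp/$1/$2"' _ "$host" "$port" 2>/dev/null; then
      echo "$port: open"
    else
      echo "$port: closed or filtered"
    fi
  done
}

# 4317 = OTLP endpoint, 8888 = collector metrics, 9090 = Prometheus
report_ports localhost 4317 8888 9090
```

If the collector runs on another machine, pass its hostname instead; a port that is open on the collector host but not from your machine points to a firewall or port-binding issue.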

### Incorrect Cost Calculations

**Problem**: Cost metrics don't match expected values.

**Note**: Cost metrics are approximations. For official billing figures, use your provider's console:
- Anthropic API users: Check Anthropic Console
- AWS users: Check AWS Cost Explorer
- Google Cloud users: Check GCP Billing
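
To judge how far the metrics drift from the bill, you can compute the relative gap `(estimated - billed) / billed * 100`. In this sketch, `cost_gap_percent` is a hypothetical helper and the sample amounts are made up; it assumes both figures cover the same period and currency.

```bash
# Hypothetical helper: percentage gap between the telemetry estimate and the bill.
# Negative output means the metrics under-report; positive means they over-report.
cost_gap_percent() {
  LC_ALL=C awk -v estimated="$1" -v billed="$2" 'BEGIN {
    if (billed == 0) {
      print "billed amount must be non-zero" > "/dev/stderr"
      exit 1
    }
    printf "%.1f\n", (estimated - billed) / billed * 100
  }'
}

# Made-up amounts for illustration: 95 estimated, 100 billed
cost_gap_percent 95 100  # prints -5.0
```

A large negative gap may mean some sessions ran without telemetry enabled, so their usage never reached the metrics.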

## Getting Help

If these solutions don't resolve your issue:

1. Run diagnostics:
   ```bash
   claude /doctor
   ```

2. Report bugs:
   ```bash
   claude /bug
   ```

3. Check the official documentation:
   - [Claude Code Troubleshooting](https://docs.anthropic.com/en/docs/claude-code/troubleshooting)
   - [Claude Code GitHub Issues](https://github.com/anthropics/claude-code/issues)

4. For telemetry-specific issues:
   - Review your OTEL collector logs
   - Check Prometheus targets at http://localhost:9090/targets
   - Verify that your organization's firewall rules allow traffic to the collector
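
The telemetry checks above can be gathered into one file to attach to a report. This is a minimal sketch: `collect_diagnostics` is a hypothetical helper, the `otel-collector` service name is an assumption about your compose file, and it reads targets from the Prometheus HTTP API on `localhost:9090`.

```bash
# Hypothetical helper: write telemetry diagnostics to the given file.
# Each step tolerates failure so error messages end up in the report too.
collect_diagnostics() {
  {
    echo "== telemetry environment =="
    # Leave out *HEADERS* variables, which can contain credentials
    env | grep -E '^(CLAUDE_CODE_ENABLE_TELEMETRY|OTEL_)' | grep -v HEADERS || true

    echo "== containers =="
    docker-compose ps || true

    echo "== collector logs =="
    # Assumption: the collector service is named otel-collector
    docker-compose logs --tail=100 otel-collector || true

    echo "== Prometheus targets =="
    curl -sS --max-time 5 http://localhost:9090/api/v1/targets || true
  } > "$1" 2>&1
}

# Usage (from the directory containing your compose file):
#   collect_diagnostics telemetry-diagnostics.txt
```

Review the file for internal hostnames or secrets before sharing it.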